# clangd-lsp

C/C++ language server (clangd) for Claude Code, providing code intelligence, diagnostics, and formatting.

## Supported Extensions
`.c`, `.h`, `.cpp`, `.cc`, `.cxx`, `.hpp`, `.hxx`, `.C`, `.H`
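
To check whether a file matches this list, a minimal sketch follows. The helper name `is_supported_file` and the sample file names are hypothetical. It mirrors the list above and is not the plugin's own matching logic.

```bash
# Hypothetical helper: succeeds if the name ends in a listed extension.
is_supported_file() {
  case "$1" in
    *.c|*.h|*.cpp|*.cc|*.cxx|*.hpp|*.hxx|*.C|*.H) return 0 ;;
    *) return 1 ;;
  esac
}

# Hypothetical sample names
for f in main.cpp util.H notes.txt; do
  if is_supported_file "$f"; then
    echo "$f: supported"
  else
    echo "$f: not supported"
  fi
done
```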

## Installation

### Via Homebrew (macOS)
```bash
brew install llvm
# Add to PATH: export PATH="/opt/homebrew/opt/llvm/bin:$PATH"
```
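
An `export` typed at the prompt lasts only for the current shell session. One way to make it persist is sketched below, assuming your shell reads a startup file such as `~/.zshrc`. The helper name `persist_path` is hypothetical.

```bash
# Hypothetical helper: append a PATH export to a startup file, at most once.
# Usage: persist_path <directory> <startup-file>
persist_path() {
  dir="$1"
  rc_file="$2"
  # Escape $PATH so it expands when the startup file is read, not now.
  line="export PATH=\"$dir:\$PATH\""
  # -q quiet, -s ignore a missing file, -x whole line, -F literal string
  grep -qsxF "$line" "$rc_file" || printf '%s\n' "$line" >> "$rc_file"
}
```

For example, run `persist_path "$(brew --prefix llvm)/bin" ~/.zshrc` and open a new terminal. The `grep` check keeps repeated runs from adding duplicate lines.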

### Via package manager (Linux)
```bash
# Ubuntu/Debian
sudo apt install clangd

# Fedora
sudo dnf install clang-tools-extra

# Arch Linux
sudo pacman -S clang
```
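
The package name differs by distribution, so a setup script might pick the command based on which package manager is present. This is a minimal sketch, assuming the first of `apt`, `dnf`, or `pacman` found on `PATH` is the right one. The helper name `clangd_install_cmd` is hypothetical.

```bash
# Hypothetical helper: print the install command for a package manager.
clangd_install_cmd() {
  case "$1" in
    apt)    echo "sudo apt install clangd" ;;
    dnf)    echo "sudo dnf install clang-tools-extra" ;;
    pacman) echo "sudo pacman -S clang" ;;
    *)      return 1 ;;
  esac
}

# Assumption: the first package manager found on PATH is the system's own.
for pm in apt dnf pacman; do
  if command -v "$pm" >/dev/null 2>&1; then
    clangd_install_cmd "$pm"
    break
  fi
done
```

The sketch prints the command instead of running it, so you can review it before using `sudo`.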

### Windows
Download an installer from [LLVM releases](https://github.com/llvm/llvm-project/releases), or install with winget:
```bash
winget install LLVM.LLVM
```
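
### Verifying the installation
Whichever method you use, it is worth confirming that `clangd` can be found on `PATH`. A minimal sketch follows, assuming the plugin locates `clangd` through `PATH` and that a Bash-compatible shell is available (for example, Git Bash on Windows). The helper name `check_on_path` is hypothetical.

```bash
# Hypothetical helper: report where a command lives, or fail if it is missing.
check_on_path() {
  if command -v "$1" >/dev/null 2>&1; then
    echo "found: $(command -v "$1")"
  else
    echo "missing: $1"
    return 1
  fi
}

# Assumption: the plugin finds clangd via PATH.
# Print the version only when the binary is found.
if check_on_path clangd; then
  clangd --version
fi
```

If `clangd` is reported missing, the directory containing it likely needs to be added to `PATH`, or the terminal may need to be reopened.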

## More Information
- [clangd Website](https://clangd.llvm.org/)
- [Getting Started Guide](https://clangd.llvm.org/installation)
